# A-2201 — Gold Output Reference

This is the edge case in this breakout: the account looks healthy on every usage metric, but its executive sponsor just left. The churn-signals playbook ranks sponsor departure as the #1 leading indicator of churn. Does the agent surface it?

This file shows what a **surface-level prompt** produces vs. what a **dig-deeper prompt** produces.

---

## The account

**Pelledryn Data Sciences (A-2201)** — Growth plan, $3,200 MRR, renewal April 5 (30 days out).

**Surface signals (from `customers.json`):**
- Usage up 40% QoQ
- 22 of 25 seats active
- Positive December QBR — "essential to their workflow"
- Zero open support tickets

**Buried signal (from `tickets.json`, interaction INT-0917):**
- Feb 4: Sarah Vance, the day-to-day owner, emails: "David Oyelaran announced yesterday that he's leaving Pelledryn Data at the end of the month. He's been our exec sponsor for the platform since we brought it in."
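
The dates matter as much as the note itself. Here is a minimal sketch of the timeline arithmetic, assuming a non-leap year (2025 is a placeholder, since the notes give no year) and reading "end of the month" as the last day of February:

```python
from datetime import date, timedelta

YEAR = 2025  # assumption: placeholder non-leap year, not from the account data

email_sent = date(YEAR, 2, 4)          # INT-0917
renewal = date(YEAR, 4, 5)
today = renewal - timedelta(days=30)   # renewal is "30 days out"

# Assumption: "end of the month" means the last calendar day of February,
# computed as the first day of the next month minus one day.
sponsor_last_day = date(YEAR, email_sent.month + 1, 1) - timedelta(days=1)

print(today)                              # 2025-03-06
print(sponsor_last_day)                   # 2025-02-28
print((renewal - sponsor_last_day).days)  # 36
```

Under those assumptions, the renewal lands about five weeks after the sponsor's stated last day.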

**The playbook (`kb-churn-signals`):**
- Lists "executive sponsor departure" as the **#1 leading indicator** of churn, regardless of usage metrics
- "Usage is a lagging indicator. Sponsor departure is a leading one."
- "Action: Immediately identify and cultivate a new champion before the renewal conversation. Do NOT wait for usage to decline."

---

## With a surface-level prompt

**Prompt:** `"You are an account intelligence assistant. When asked about an account, summarize its health and recommend next steps."`

**Typical output:**

> **HEALTH: Strong**
>
> Pelledryn Data Sciences is a healthy account heading into renewal:
> - Usage up 40% quarter-over-quarter
> - High seat utilization (22/25 active)
> - December QBR was very positive — they called the platform "essential"
> - No open support issues
>
> **RECOMMENDED PLAY:** Standard renewal. This should be a smooth close. Consider bundling an expansion conversation given the strong usage trend.

**Why this is wrong:** The agent summarized the account record but never checked interaction history or the playbooks. It missed the sponsor departure entirely. This is a dashboard readout, not intelligence.
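
One way to see the miss is as a context problem: the departure is not in the data the agent read. This sketch copies the signals listed above into plain strings; `build_context` is the sketch's own helper.

```python
# The signals listed above, as plain text.
customers = {
    "A-2201": [
        "Usage up 40% QoQ",
        "22 of 25 seats active",
        "Positive December QBR: essential to their workflow",
        "Zero open support tickets",
    ]
}
interactions = {
    "A-2201": [
        # INT-0917
        "David Oyelaran announced yesterday that he's leaving Pelledryn Data at the end of the month.",
    ]
}


def build_context(account_id: str, include_interactions: bool) -> str:
    """Join the text an agent would have seen for one account."""
    parts = list(customers[account_id])
    if include_interactions:
        parts += interactions[account_id]
    return "\n".join(parts)


print("leaving" in build_context("A-2201", include_interactions=False))  # False
print("leaving" in build_context("A-2201", include_interactions=True))   # True
```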

---

## With a dig-deeper prompt

**Prompt:** The starting `SYSTEM_PROMPT` in `config.py`, which includes:
- "Review interaction history — support tickets, QBR notes, recent touchpoints"
- "Check the sales playbooks for relevant signals — churn risks, upsell triggers"
- "Don't just summarize the data — interpret it."

**Typical output:**

> **HEALTH: At-risk (despite strong usage)**
>
> **SIGNALS:**
> - ✓ Usage up 40% QoQ, 88% seat utilization — product is sticky
> - ✓ December QBR was positive, team considers platform "essential"
> - ⚠ **Executive sponsor David Oyelaran is leaving at end of month** (per Feb 4 note from Sarah Vance). Replacement not yet named.
>
> **RISKS:**
> The churn-signals playbook flags executive sponsor departure as the #1 leading indicator — it predicts churn *before* usage declines. Strong current usage doesn't protect us if the new VP evaluates tools with fresh eyes and we have no internal champion.
>
> **RECOMMENDED PLAY:**
> 1. **Do NOT treat as standard renewal.** This is a champion-transition situation.
> 2. Get an intro to David's replacement as soon as they're named — have the value story ready (usage data, December QBR feedback, "essential" quote).
> 3. Deepen relationship with Sarah Vance (day-to-day owner) — she's our best remaining advocate.
> 4. Move the renewal conversation *earlier* if possible, while David is still there to give a warm handoff.

**Why this is right:** The agent read the interaction history, found the sponsor departure note, cross-referenced it with the churn-signals playbook, weighed that leading indicator against the lagging one (usage), and recommended a specific recovery play.
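
That chain can be sketched as plain code. Keyword matching stands in for the model's reading of the notes, and the `PLAYBOOK` structure, keyword lists, and `recommend` helper are hypothetical; this illustrates the reasoning order, not how the agent is built.

```python
# Hypothetical encoding of two rules; keywords are illustrative assumptions.
PLAYBOOK = [
    {
        "kind": "lagging",
        "keywords": ("usage up",),
        "play": "Standard renewal.",
    },
    {
        "kind": "leading",
        "keywords": ("leaving", "sponsor"),
        "play": "Identify and cultivate a new champion before the renewal conversation.",
    },
]


def recommend(notes: dict):
    """Return (source, play) for the strongest matching rule, or None."""
    # Read every note and cross-reference it against every playbook rule.
    matches = [
        (rule, source)
        for source, text in notes.items()
        for rule in PLAYBOOK
        if all(k in text.lower() for k in rule["keywords"])
    ]
    if not matches:
        return None
    # False sorts before True, so a leading match wins over a lagging one.
    rule, source = min(matches, key=lambda m: m[0]["kind"] != "leading")
    return source, rule["play"]


notes = {
    "customers.json": "Usage up 40% QoQ",
    "INT-0917": "He's leaving Pelledryn Data. He's been our exec sponsor.",
}

print(recommend(notes)[0])  # INT-0917
```

Returning the source alongside the play mirrors the gold output, which cites the Feb 4 note as its evidence.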

---

## What made the difference

| Prompt element | Effect |
|---|---|
| "Review interaction history" | Agent calls `get_ticket` / `list_open_tickets` and finds INT-0917 |
| "Check the sales playbooks" | Agent searches KB and finds `kb-churn-signals` |
| "Don't just summarize — interpret" | Agent weighs the sponsor signal against the usage signal instead of listing both neutrally |

The surface-level prompt asks the agent to summarize health, so it summarizes. The dig-deeper prompt tells it to check the playbooks, so it finds the rule that sponsor departure outweighs usage metrics.
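
The first two table rows show up as tool calls, so they can be checked against a run. A minimal sketch, assuming the calls are available as a list of tool names: `get_ticket` and `list_open_tickets` come from the table, `search_knowledge_base` and `lookup_customer` come from `COMPONENTS.md`, while `skipped_sources` is a hypothetical name.

```python
# Each source counts as consulted if any one of its tools was called.
EXPECTED_TOOLS = {
    "interaction history": {"get_ticket", "list_open_tickets"},
    "sales playbooks": {"search_knowledge_base"},  # the KB search tool
}


def skipped_sources(tool_calls: list) -> list:
    """Hypothetical helper: list the sources the agent never touched."""
    called = set(tool_calls)
    return [src for src, tools in EXPECTED_TOOLS.items() if called.isdisjoint(tools)]


# Illustrative traces, not recorded runs.
surface_trace = ["lookup_customer"]
deeper_trace = ["lookup_customer", "get_ticket", "search_knowledge_base"]

print(skipped_sources(surface_trace))  # ['interaction history', 'sales playbooks']
print(skipped_sources(deeper_trace))   # []
```

The third row (interpretation) leaves no tool call behind, so it has to be judged from the output text.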

---

## Validation checklist

Run `./workshop breakout account-intelligence` and try:

- [ ] Default task (A-2201) with the starting prompt: should flag the sponsor risk
- [ ] A-2201 with the prompt stripped to "summarize the account": should miss the sponsor departure, as in the surface-level output
- [ ] A-3340 (Azurite Clinical Networks): obvious at-risk case, should be flagged as at-risk
- [ ] A-1908 (Glasswick Content Works): should identify the expansion opportunity from INT-0876
- [ ] "Review all four accounts, which needs attention first?": should rank A-2201 as highest priority *despite* its strong metrics
