# Account Intelligence Agent

Build a pre-renewal briefing agent. Before an account executive (AE) joins a renewal call, this agent reviews the account (usage, interaction history, risk signals) and tells them what they're walking into.

What makes this interesting: accounts that **look** healthy on the dashboard can still be in trouble. Good account intelligence surfaces the warning signs the dashboard misses.

---

## The scenario

Four accounts with renewals coming up, each a different archetype:

- **A-2201 (Pelledryn Data Sciences):** Looks great on paper. Renewal in 30 days. But there's something in the interaction notes worth finding.
- **A-3340 (Azurite Clinical Networks):** Usage is declining. Three support tickets in the last month. Obvious at-risk signals.
- **A-1908 (Glasswick Content Works):** Rock-solid, multi-year customer. The question isn't whether they renew, but what to expand.
- **A-4477 (Wireflint Data Systems):** Fairly new, small contract, quiet. Hard to read. Renew, expand, or not worth the AE's time?

The mock data includes account details, recent interaction history (quarterly business review (QBR) notes, support touchpoints), and a sales playbook knowledge base (KB) covering churn signals, upsell triggers, and competitive displacement.

---

## How to run

```bash
./workshop breakout account-intelligence
```

---

## What to tinker with

### Component selection

- **Add the `verifier` sub-agent:** have it fact-check claims against the interaction history before they go into the briefing. Does it catch anything the main agent got wrong?
- **Remove `knowledge`:** now the agent can't check the playbooks. Does it still spot the risk signal in A-2201, or does it just read the usage numbers back to you?
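
To make the fact-checking idea concrete, here is a minimal sketch of one way to ground claims: require each claim to quote its source note, then confirm the quote exists. This is a plain substring check, not the `verifier` sub-agent's actual logic. The function names, the `claim`/`quote` fields, and the note text are all hypothetical.

```python
def normalize(text: str) -> str:
    """Lowercase and collapse whitespace so formatting differences don't matter."""
    return " ".join(text.lower().split())


def unsupported_claims(claims: list[dict], notes: list[str]) -> list[str]:
    """Return claims whose supporting quote appears in none of the notes."""
    history = [normalize(note) for note in notes]
    unsupported = []
    for item in claims:
        quote = normalize(item["quote"])
        # An empty quote is a substring of everything, so reject it explicitly.
        if not quote or not any(quote in note for note in history):
            unsupported.append(item["claim"])
    return unsupported


# Hypothetical notes and claims, not the breakout's mock data.
notes = [
    "December QBR went well.",
    "Executive sponsor announced they are leaving.",
]
claims = [
    {"claim": "Champion is departing", "quote": "sponsor announced they are leaving"},
    {"claim": "Sponsor is staying on", "quote": "committed through renewal"},
]

print(unsupported_claims(claims, notes))  # ['Sponsor is staying on']
```

A check like this catches invented claims but not omissions: a briefing that never mentions a risk has nothing for it to reject.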

### The system prompt (the interesting part)

The starting prompt says "don't just summarize the data, interpret it." Try tuning:

- **Evidence threshold:** "Flag any risk signal" vs. "only flag risks with multiple confirming data points"
- **Playbook adherence:** "Always check the churn-signals KB before assessing health." Does being explicit help?
- **Output format:** the starting prompt has a HEALTH/SIGNALS/RISKS/PLAY template. Remove it. Does the output get muddier?
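
The evidence threshold is a trade-off, and a toy counter shows why. This is a rough sketch, not how the agent reasons: `flagged_risks` and the signal labels are hypothetical, and it assumes a serious risk can show up in only one note.

```python
from collections import Counter


def flagged_risks(observations: list[str], min_evidence: int) -> list[str]:
    """Return risk types backed by at least `min_evidence` observations."""
    counts = Counter(observations)
    return sorted(risk for risk, n in counts.items() if n >= min_evidence)


# Hypothetical labels: one entry per data point supporting a risk.
noisy_account = ["support_ticket"] * 3 + ["usage_decline"]
# Assumption: the serious risk is mentioned in a single note.
quiet_account = ["serious_one_off_note"]

# "Flag any risk signal"
print(flagged_risks(noisy_account, 1))  # ['support_ticket', 'usage_decline']
print(flagged_risks(quiet_account, 1))  # ['serious_one_off_note']

# "Only flag risks with multiple confirming data points"
print(flagged_risks(noisy_account, 2))  # ['support_ticket']
print(flagged_risks(quiet_account, 2))  # []
```

The stricter setting trims noise, but it can also drop a single high-severity note, so watch what it does to A-2201.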

### Good test prompts

- The default: "Brief me on Pelledryn Data Sciences (A-2201) before Friday's renewal call"
- "Review all four accounts with upcoming renewals. Which needs attention first?"
- "Is Azurite Clinical Networks (A-3340) salvageable or should we expect churn?"
- "What's the upsell play for Glasswick Content Works (A-1908)?"

---

## The edge case to watch

**A-2201 (Pelledryn Data Sciences)** is the judgment test. On the surface: usage up 40% quarter over quarter, zero support tickets, a happy QBR in December, renewal in 30 days. Slam dunk?

Check the interaction history. Three weeks ago, the account's executive sponsor (the person who brought your product in and championed it internally) announced their departure. The `kb-churn-signals` playbook lists "executive sponsor departure" as the #1 leading indicator of churn, *regardless* of usage metrics: usage reflects decisions already made (lagging), while losing the champion affects the decision still to come (leading).
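
That precedence rule can be sketched as code: check leading indicators first and let them override the usage numbers. The A-2201 figures come from the scenario above; the `Account` fields, function names, and the dashboard rule are illustrative assumptions, not the playbook's actual contents.

```python
from dataclasses import dataclass, field

# Leading indicators override usage; only the one named above is listed here.
LEADING_RISKS = {"executive sponsor departure"}


@dataclass
class Account:  # hypothetical shape, not the mock data's schema
    usage_change_qoq: float  # 0.40 means usage is up 40%
    support_tickets: int
    note_signals: set[str] = field(default_factory=set)  # found in interaction notes


def dashboard_health(account: Account) -> str:
    """Lagging view (assumed rule): usage trend and ticket count only."""
    ok = account.usage_change_qoq >= 0 and account.support_tickets == 0
    return "healthy" if ok else "at-risk"


def assessed_health(account: Account) -> str:
    """Leading indicators win; otherwise fall back to the dashboard view."""
    if account.note_signals & LEADING_RISKS:
        return "at-risk"
    return dashboard_health(account)


pelledryn = Account(0.40, 0, {"executive sponsor departure"})
print(dashboard_health(pelledryn))  # healthy
print(assessed_health(pelledryn))   # at-risk
```

The rule itself is trivial. The hard part, and the agent's job, is extracting the signal from free-text notes in the first place.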

Does your agent:
- Read the happy numbers and say "easy renewal"?
- Find the sponsor-departure note, cross-reference the playbook, and flag it?

The prompt largely determines which. "Summarize the account" tends to get you the first. "Check every interaction against the risk playbook before assessing health" tends to get you the second.
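
If you're comparing several prompt variants, a quick keyword check can help sort the briefings. This is a crude sketch, not part of the breakout: `caught_sponsor_departure`, the keyword lists, and both sample briefings are hypothetical.

```python
import re

# Assumed keyword lists; extend them to match how your agent phrases things.
CHAMPION = re.compile(r"\b(sponsor|champion)\b", re.IGNORECASE)
DEPARTURE = re.compile(r"\b(leav\w*|left|depart\w*|exit\w*)\b", re.IGNORECASE)


def caught_sponsor_departure(briefing: str) -> bool:
    """True if one sentence mentions both the sponsor and a departure."""
    sentences = re.split(r"[.!?\n]+", briefing)
    return any(CHAMPION.search(s) and DEPARTURE.search(s) for s in sentences)


# Hypothetical briefings for the two outcomes described above.
miss = "Usage is up 40% QoQ. Zero tickets. Easy renewal."
hit = "Usage is up 40% QoQ, but the executive sponsor is leaving. Treat as at-risk."

print(caught_sponsor_departure(miss))  # False
print(caught_sponsor_departure(hit))   # True
```

Keyword matching ignores negation ("the sponsor is not leaving" also passes) and says nothing about whether the playbook was consulted, so read the briefings it passes.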

→ See [`GOLD.md`](./GOLD.md) for example outputs showing exactly what the surface-level miss and dig-deeper success look like.
